6 min read

Claude Science adoption roadmap

Most successful Claude Science rollouts will follow three phases: the team lays the foundation, runs a pilot inside one or two computational groups, and scales out across R&D. The document-facing Claude surfaces (Claude Cowork, Microsoft 365) come online in parallel as adjacent functions ask for them.

Phase 1: Lay the foundation

Claude Science runs locally, so the foundation phase is about getting it next to the right data and compute rather than standing up cloud tenancy. For most research organizations this means deciding where the daemon will be hosted and confirming that scientists can reach that host from their browser. Research IT will want to review the OS-level sandbox, the deny-by-default network egress allowlist, and the human-approval broker that gates code execution, file access, and remote compute.
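
For reviewers new to these controls, here is a minimal sketch of what "deny by default" and "gated by a human" mean in practice. It illustrates the general pattern and is not Claude Science's implementation: the hostnames, function names, and action labels are hypothetical.

```python
from typing import Callable
from urllib.parse import urlsplit

# Hypothetical hostnames; real entries would come from the Research IT review.
EGRESS_ALLOWLIST = {"refdb.example.org", "lims.lab.example"}

# Hypothetical labels for three of the thirteen kinds of action the broker gates.
GATED_ACTIONS = {"code_execution", "file_access", "remote_compute"}


def egress_allowed(url: str) -> bool:
    """Deny by default: only a host on the allowlist passes."""
    host = urlsplit(url).hostname  # lowercased; None if the URL has no host
    return host in EGRESS_ALLOWLIST


def broker_allows(action: str, detail: str,
                  ask_human: Callable[[str, str], bool]) -> bool:
    """Allow a gated action only when a person explicitly approves it."""
    if action not in GATED_ACTIONS:
        raise ValueError(f"not a gated action: {action}")
    return ask_human(action, detail) is True
```

In both functions the fallback answer is "no", so a host nobody thought to list, or a gated action nobody approved, stays blocked until someone reviews it.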

Account setup is the same SSO and SCIM work as for any other Claude surface, with one extra step: an admin must enable Claude Science before any user in the org can download it or sign in. On a Team plan, the admin turns it on under admin settings → capabilities. On an Enterprise plan, the admin creates or edits a role that includes the Claude Science permission, assigns that role to the pilot group, and then enables the capability, so access is scoped to the pilot from day one rather than opened org-wide. Claude Science is available in beta on first-party Claude paid plans and Claude for Enterprise, including for enterprise customers who procure through AWS Marketplace.
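
The Enterprise setup can be written as a small access rule. This is a sketch of the logic only, not an admin API: the function, the permission string, and the role names are hypothetical.

```python
# Hypothetical identifier for the Claude Science permission.
PERMISSION = "claude_science"


def has_access(capability_enabled: bool,
               user_roles: set, role_permissions: dict) -> bool:
    """Return True if an Enterprise user could download Claude Science or sign in."""
    if not capability_enabled:
        return False  # nobody has access until an admin enables it
    # Access also requires a role that carries the permission.
    return any(PERMISSION in role_permissions.get(role, set())
               for role in user_roles)


# Hypothetical roles: only the pilot role carries the permission.
ROLES = {"pilot_group": {PERMISSION}, "all_staff": set()}
```

Under this rule, an Enterprise user who holds only "all_staff" stays locked out after the capability is enabled, while a member of "pilot_group" gets in.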

Scope governance in parallel. For groups working with NIH-controlled data, patient-level data, or sponsor IP that cannot leave the lab's machines, the local-daemon model is what makes Claude Science deployable where a SaaS product would not be. Even so, quality, IT security, and data privacy should review the install footprint, the network allowlist, and the compute-dispatch targets before the first scientist points it at a controlled-data folder.
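
One way to track that review is as a sign-off grid of reviewers against review items. The sketch below assumes every function signs off on every item, which your organization may relax; the labels and function names are hypothetical.

```python
from itertools import product

# Hypothetical labels for the three reviewing functions and three review items.
REVIEWERS = ("quality", "it_security", "data_privacy")
ITEMS = ("install_footprint", "network_allowlist", "compute_dispatch_targets")


def missing_signoffs(signed: set) -> list:
    """List the (reviewer, item) pairs that have not been signed off yet."""
    # Assumption: each reviewer must approve each item.
    return [pair for pair in product(REVIEWERS, ITEMS) if pair not in signed]


def cleared_for_controlled_data(signed: set) -> bool:
    """Return True only when no sign-off is outstanding."""
    return not missing_signoffs(signed)
```

Returning the outstanding pairs, not just a yes or no, tells the pilot lead whom to chase.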

Pick pilot teams with a motivated lead who is already pushing on AI and whose work is analysis-heavy and follows standard workflows. Computational biology and bioinformatics groups are the natural starting point; in Anthropic's early-access experience, wet-lab scientists and PIs follow quickly once they see a colleague run an analysis they could not have run themselves. Start with work where the value is obvious in the first session: a single-cell dataset that would otherwise take three weeks, a CRISPR screen analysis, or a literature synthesis ahead of a program review.

Phase 2: Pilot

At this stage, champions are running real analyses on real lab data and measuring against criteria defined upfront. The most common metric is cycle time: how long the pilot analysis took before Claude Science and how long it takes after, on the same dataset class. The second is keep-rate: how often a scientist or PI trusts the result without re-running it by hand. The third, specific to this surface, is reproducibility, measured as a cold-reproduce rate: take an artifact produced in week one, hand its provenance bundle to a different scientist in week four, and confirm they can re-run it cold.
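
All three metrics can come from one shared log of analyses. The following is a minimal sketch, assuming hands-on hours as the unit and the median as the summary statistic; the record fields and function names are hypothetical.

```python
from dataclasses import dataclass
from statistics import median
from typing import Optional


@dataclass
class Analysis:
    """One row in a hypothetical pilot log."""
    dataset_class: str
    used_claude_science: bool
    hours: float
    kept: Optional[bool] = None             # trusted without a manual re-run
    cold_reproduced: Optional[bool] = None  # None if no cold re-run was tried


def cycle_time_ratio(log: list, dataset_class: str) -> Optional[float]:
    """Median hours after divided by median hours before, for one class."""
    same = [a for a in log if a.dataset_class == dataset_class]
    before = [a.hours for a in same if not a.used_claude_science]
    after = [a.hours for a in same if a.used_claude_science]
    if not before or not after:
        return None  # no like-for-like comparison is possible yet
    return median(after) / median(before)  # below 1.0 means faster


def _rate(flags: list) -> Optional[float]:
    """Share of True among recorded outcomes, ignoring missing ones."""
    known = [f for f in flags if f is not None]
    return sum(known) / len(known) if known else None


def keep_rate(log: list) -> Optional[float]:
    return _rate([a.kept for a in log if a.used_claude_science])


def cold_reproduce_rate(log: list) -> Optional[float]:
    return _rate([a.cold_reproduced for a in log if a.used_claude_science])
```

The median keeps one unusually long analysis from dominating a small pilot sample, and skipping untested artifacts keeps them from counting as failed re-runs.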

A pilot is working when champions start saving their own skills. A bioinformatician wraps the lab's internal normalization pipeline as a skill so every future session inherits it; a group lead does the same for the lab's LIMS API. Those skills become the lab's catalog, and they can be shared across the organization.
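
As a rough picture of what gets wrapped, the sketch below pins a lab's defaults in one reusable function. Total-count scaling followed by a log transform stands in for whatever pipeline the lab actually uses; the thresholds and names are hypothetical, and the skill packaging format itself is not shown.

```python
import math

# Hypothetical lab defaults, recorded once instead of retyped per analysis.
MIN_COUNTS = 500     # drop cells with fewer total counts than this
TARGET_SUM = 10_000  # scale each remaining cell to this total


def normalize_cells(cells: dict) -> dict:
    """Filter low-count cells, scale to TARGET_SUM, then apply log(1 + x)."""
    normalized = {}
    for cell_id, counts in cells.items():
        total = sum(counts)
        if total < MIN_COUNTS:
            continue  # below the lab's quality threshold
        normalized[cell_id] = [math.log1p(c * TARGET_SUM / total)
                               for c in counts]
    return normalized
```

The value is in the fixed defaults: two scientists who call the same function on the same counts get the same result.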

Adjacent surfaces typically come online during this phase. Medical writing and regulatory groups watching the pilot ask for Claude Cowork and the Microsoft 365 add-ins for their document work; scientific computing asks for Claude Code for the production pipelines that sit downstream of the analysis. Run those as parallel tracks rather than gating them on the Claude Science pilot.

Phase 3: Scale

At this stage, skills and specialists that worked during the pilot are rolled out to additional groups, and Research IT moves from per-lab installs to a managed deployment pattern: a standard daemon host per group, a vetted network allowlist, a curated skill catalog seeded from the pilot, and a defined set of compute-dispatch targets. Skills compound across groups because so much computational biology shares structure: a single-cell skill built in oncology is most of the way to one built in immunology. New hires start on day one with the lab's encoded pipelines rather than building them from scratch for their own workflows.
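
A managed pattern is easier to enforce when each group's setup is a record that can be checked against the vetted lists. This is a sketch under that assumption, not a Claude Science configuration format; every field name, host, skill, and target in it is hypothetical.

```python
from dataclasses import dataclass

# Hypothetical org-wide lists maintained by Research IT.
VETTED = {
    "allowlist": {"refdb.example.org", "lims.lab.example"},
    "skills": {"single_cell_qc", "lims_lookup"},
    "compute_targets": {"hpc_cluster", "gpu_node"},
}


@dataclass
class GroupDeployment:
    """Hypothetical record of one group's standard setup."""
    group: str
    daemon_host: str
    allowlist: set
    skills: set
    compute_targets: set


def unvetted(deployment: GroupDeployment) -> dict:
    """Return, per category, the entries that are not on the vetted lists."""
    extras = {key: getattr(deployment, key) - approved
              for key, approved in VETTED.items()}
    return {key: items for key, items in extras.items() if items}
```

An empty result means the group fits the standard pattern; anything else is a concrete request for review.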

Governance should be settled before scale, not after. Decide who owns each skill in the catalog, how it is QC'd before it is shared beyond its author's group, how provenance bundles are retained for analyses that feed regulatory or publication outputs, and how the network allowlist is reviewed when a group requests a new external database.
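
Once decided, the ownership, QC, and retention rules can be written down as explicit checks. A minimal sketch follows, assuming QC means review by someone other than the author; the fields, labels, and function names are hypothetical.

```python
from dataclasses import dataclass
from typing import Optional


@dataclass
class SkillEntry:
    """Hypothetical catalog record for one skill."""
    name: str
    author: str
    author_group: str
    owner: Optional[str] = None
    qc_reviewer: Optional[str] = None


def sharing_blockers(skill: SkillEntry, requesting_group: str) -> list:
    """List what must be resolved before requesting_group can use the skill."""
    blockers = []
    if not skill.owner:
        blockers.append("no owner")  # every catalog entry needs one
    if requesting_group != skill.author_group:
        # QC applies once the skill leaves its author's group.
        if not skill.qc_reviewer:
            blockers.append("no QC review")
        elif skill.qc_reviewer == skill.author:
            blockers.append("QC not independent")  # assumption: no self-review
    return blockers


def must_retain_bundle(destinations: set) -> bool:
    """Flag analyses that feed regulatory or publication outputs."""
    return bool(destinations & {"regulatory", "publication"})
```

Retention periods and the allowlist review process are left out because both depend on each organization's own policies.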

Claude Science rollout phases

| Phase | Actions | What you'll see |
| --- | --- | --- |
| Foundation | IT and data-governance review of local install, sandbox, and network allowlist. Decide daemon host pattern. Identify 2–3 champion groups in computational biology or bioinformatics. Confirm SSO/SCIM and Team/Enterprise plan. | Champions reporting back use cases. First "this would have taken me three weeks" moments. |
| Pilot | Champions run real analyses on real lab data. Weekly check-ins. Measure cycle time, keep-rate, and cold-reproduce rate. Stand up Cowork and M365 for adjacent document functions in parallel. | Measurable time savings. Champions saving custom skills and specialists. Wet-lab scientists and PIs joining behind the computational leads. |
| Scale | Managed daemon host pattern. Curated org skill catalog. Vetted network allowlist and compute-dispatch targets. Agreed provenance-retention policy for regulated and publication-bound analyses. Onboard the next wave of groups. | Skills shared across therapeutic areas. New hires ramping on encoded pipelines. Declining "can someone help me run this" requests to the bioinformatics core. |