3 min read

Foreword

Life sciences organizations are at a turning point in their AI adoption journeys, and researchers on the ground are the ones responsible for putting this new technology to work.

Deloitte's 2026 Life Sciences Outlook, a survey of 280 biopharma and medtech leaders, found that 78% expect AI to play a central role in driving major change this year, yet only 14% report full implementation of AI tools in daily workflows, with another 40% still working toward it. Anthropic's internal research, drawn from interviews with researchers across chemistry, physics, biology, and computational fields, found that 91% of scientists want more AI in their research, while 79% named trust and reliability as their number-one barrier to adoption.

A biologist's day spans literature, experiment design, data wrangling, analysis, figures, and writing, but the tools for that work are scattered across PubMed, Jupyter, R, a cluster terminal, scientific data renderers, spreadsheets, and more. The labs and R&D orgs pulling ahead aren't the ones with the most compute or the biggest bioinformatics teams; they're the ones that have collapsed the distance between a scientist's question and a defensible result. Everyone else is still paying a toil tax on every experiment, and the gap only compounds.

Claude Science (in beta) is Anthropic's answer to this problem: an application for every digital step of life science, built to run next to the scientist's data and produce results that can be traced, reproduced, and defended. It sits inside a broader Claude product family that includes Claude Chat, Claude Cowork, Claude Code, Claude for Microsoft 365, the Claude Platform, and Claude Managed Agents. Life sciences organizations like Novo Nordisk, the Garvan Institute, and Benchling use this product family for the document, regulatory, and enterprise work that surrounds the science.

This guide covers which surface to reach for and when, then goes deep on deploying Claude Science inside a research organization, with customer examples and a rollout roadmap. Claude Science is intended for research use and is not designed for clinical or diagnostic decision-making. Items highlighted as being on Anthropic's roadmap are subject to change and do not represent a commitment.

Let's dive in.