Function and workflow use cases

Claude Science was built for a scientist's most analysis-heavy and repetitive work. It handles pipeline assembly, database wrangling, and figure iteration so your time goes to design decisions and interpreting results. The sections below show what that looks like across the research lifecycle and note the adjacent Claude surfaces that apply once the work crosses into documents and submissions.

Discover and plan

Early-stage work means reading, reconciling, and designing across the literature, public databases, and the lab's prior results. Claude Science compresses that cycle with:

  • Literature review and synthesis across primary sources, with citation verification by the background reviewer
  • Target and indication assessment from PubMed, ChEMBL, ClinicalTrials.gov, Open Targets, and internal program files
  • Experiment and protocol design, construct design, and assembly strategy for ordering
  • Competitive trial scans cross-referenced with preclinical model availability
  • Hypothesis generation against pathway and ontology references
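One common way to generate hypotheses against pathway references is an over-representation test: ask whether a hit list overlaps a pathway more than chance would predict. The snippet below is a minimal sketch using a one-sided hypergeometric test with a Bonferroni correction. That choice of test, the function name, the gene IDs, and the pathway sets are all illustrative assumptions, not how Claude Science necessarily does it.

```python
from math import comb


def enrichment_p(hits, pathway, background):
    """Hypothetical helper: hypergeometric P(overlap >= observed overlap)."""
    # Only genes that were actually measured can count toward the test.
    hits = set(hits) & background
    pathway = set(pathway) & background
    total, in_pathway, drawn = len(background), len(pathway), len(hits)
    overlap = len(hits & pathway)
    # Count the draws with at least the observed overlap (upper tail).
    tail = sum(
        comb(in_pathway, i) * comb(total - in_pathway, drawn - i)
        for i in range(overlap, min(in_pathway, drawn) + 1)
    )
    return tail / comb(total, drawn)


# Assumption: placeholder gene IDs and pathways, not real annotations.
background = {f"g{i}" for i in range(20)}
hits = {"g0", "g1", "g2", "g3"}
pathways = {
    "pathway_A": {"g0", "g1", "g2", "g10", "g11"},
    "pathway_B": {"g12", "g13", "g14", "g15", "g16"},
}

raw = {name: enrichment_p(hits, genes, background) for name, genes in pathways.items()}
# Bonferroni: scale each p-value by the number of pathways tested, capped at 1.
adjusted = {name: min(1.0, p * len(raw)) for name, p in raw.items()}

for name in sorted(adjusted, key=adjusted.get):
    print(f"{name}: p={raw[name]:.3f}, adjusted={adjusted[name]:.3f}")
```

The background set matters: using the genes the assay measured, rather than the whole genome, avoids overstating enrichment.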

Analyze

Analysis is where most of the toil lives. Claude Science runs end-to-end pipelines with persistent kernels, agents that run quality control (QC) on their own outputs, and branching for trying alternative approaches. Typical workflows include:

  • Single-cell RNA-seq clustering, marker identification, and treatment-response analysis
  • Genomics from FASTQ through alignment, QC, and variant calling
  • CRISPR screen design and analysis
  • Proteomics quantitation and interpretation, protein structure prediction, and homolog search
  • Cheminformatics: ADMET (absorption, distribution, metabolism, excretion, and toxicity) prediction, similarity search, and structural alert flagging
  • Phylogenetic and evolutionary analysis
  • Parameter sweeps and ML modeling dispatched to a SLURM cluster or a remote GPU
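To make the parameter sweep case concrete, here is a minimal sketch of one way to spread a grid across a SLURM job array, where each array task picks its own parameter combination. SLURM sets `SLURM_ARRAY_TASK_ID` for array tasks; the job-array approach itself, the clustering parameters, their values, and the helper names are assumptions for illustration, not Claude Science's dispatch mechanism.

```python
import itertools
import os

# Assumption: hypothetical clustering parameters and values to sweep.
GRID = {"n_neighbors": [10, 15, 30], "resolution": [0.5, 1.0]}


def expand_grid(grid):
    """Hypothetical helper: list every parameter combination in a stable order."""
    names = sorted(grid)  # sorting keeps task IDs mapped to the same settings
    return [
        dict(zip(names, values))
        for values in itertools.product(*(grid[name] for name in names))
    ]


def params_for_task(grid, task_id):
    """Hypothetical helper: return the combination assigned to one array task."""
    combos = expand_grid(grid)
    if not 0 <= task_id < len(combos):
        raise IndexError(f"task {task_id} is outside 0-{len(combos) - 1}")
    return combos[task_id]


# Fall back to task 0 so the script also runs outside SLURM.
task_id = int(os.environ.get("SLURM_ARRAY_TASK_ID", "0"))
print(params_for_task(GRID, task_id))
```

This grid has six combinations, so a hypothetical batch script `run_sweep.sh` that calls this file could be submitted with `sbatch --array=0-5 run_sweep.sh`. Because the mapping is deterministic, a failed task can be rerun alone with the same settings.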

Polish and publish

Results become defensible outputs: figures with provenance, methods sections that match the code, and manuscripts edited in place. Claude Science covers:

  • Targeted figure edits requested in plain language, with every version saved
  • Methods-section drafting from the artifact's provenance bundle
  • Manuscript drafting and editing with live LaTeX and Markdown rendering
  • Progress reports and principal investigator (PI) briefings synthesized from session history and lab notes
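The link between saved figure versions and methods text that matches the code can be sketched with content hashes. This is a toy model, assuming a provenance record holds a version number, the edit request, the parameters, and SHA-256 digests of the figure and code. Those fields and the helper names are hypothetical and do not describe Claude Science's actual provenance bundle.

```python
import hashlib


def digest(data: bytes) -> str:
    """Return the SHA-256 hex digest used to fingerprint an artifact."""
    return hashlib.sha256(data).hexdigest()


def save_version(history, figure: bytes, code: bytes, params, request):
    """Hypothetical helper: append a record instead of overwriting the last one."""
    record = {  # Assumption: illustrative provenance fields
        "version": len(history) + 1,
        "request": request,
        "figure_sha256": digest(figure),
        "code_sha256": digest(code),
        "params": dict(params),  # copy so later edits cannot alter the record
    }
    history.append(record)
    return record


def methods_sentence(record, current_code: bytes) -> str:
    """Hypothetical helper: draft methods text only if the code still matches."""
    if digest(current_code) != record["code_sha256"]:
        raise ValueError("code changed since this figure version was saved")
    settings = ", ".join(f"{k}={v}" for k, v in sorted(record["params"].items()))
    return f"Figure version {record['version']} was generated with {settings}."


# Placeholder bytes stand in for real image and script files.
history = []
save_version(history, b"fig-v1", b"plot()", {"resolution": 0.5}, "first draft")
latest = save_version(
    history, b"fig-v2", b"plot(log=True)",
    {"resolution": 0.5, "y_scale": "log"}, "use a log y-axis",
)
print(methods_sentence(latest, b"plot(log=True)"))
```

Refusing to draft text when the hashes disagree is what keeps the methods section from drifting away from the code that produced the figure.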

Adjacent document and regulatory work (Cowork, Microsoft 365)

Once results leave the lab, the surrounding Claude surfaces pick up the document load, with qualified human review required before anything enters a regulated record:

  • Protocol and synopsis drafting against the sponsor shell, and clinical study report (CSR) section drafting from tables, listings, and figures (TLFs)
  • Common Technical Document (CTD) module authoring and gap analysis against current guidance
  • Serious adverse event (SAE) narrative drafting and QC, and medical information response drafting
  • Standard operating procedure (SOP) drafting, deviation write-ups, and inspection-readiness summaries
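Gap analysis and the human review gate can be pictured as two checks that must both pass before a draft is filed. The sketch below assumes a fixed list of required sections and a roster of qualified reviewers. The section names, reviewer IDs, and helper functions are hypothetical placeholders, not real guidance requirements or a validated system.

```python
# Assumption: placeholder section names and reviewer IDs.
REQUIRED_SECTIONS = ["synopsis", "methods", "efficacy", "safety"]
QUALIFIED_REVIEWERS = {"reviewer_1", "reviewer_2"}


def find_gaps(draft):
    """Hypothetical helper: list required sections that are missing or blank."""
    return [s for s in REQUIRED_SECTIONS if not draft.get(s, "").strip()]


def blockers(draft, signoffs):
    """Hypothetical helper: list every reason the draft cannot be filed yet."""
    gaps = find_gaps(draft)
    issues = [f"missing: {s}" for s in gaps]
    for section in REQUIRED_SECTIONS:
        # Each drafted section needs sign-off from a qualified human reviewer.
        if section not in gaps and signoffs.get(section) not in QUALIFIED_REVIEWERS:
            issues.append(f"unreviewed: {section}")
    return issues


draft = {"synopsis": "text", "methods": "text", "efficacy": "text", "safety": " "}
signoffs = {"synopsis": "reviewer_1", "methods": "reviewer_2"}
print(blockers(draft, signoffs))
```

Returning the full list of blockers, rather than a single pass or fail, tells the reviewer exactly what remains before the document can enter a regulated record.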