When to use which Claude surface
4 min readClaude works for life sciences teams in several ways. While Claude Science is the surface built for scientists, other Claude products cover the document, software, and enterprise work that surrounds your team's scientific discovery. Most organizations deploy more than one.
Claude Science is an application for the digital steps of research, including literature review, experiment design, data analysis, figure generation, and writeups. It runs locally next to the lab's data and compute, ships with domain capabilities across genomics, single-cell analysis, proteomics, structural biology, cheminformatics, and more, and tracks the provenance of every artifact so results can be reproduced and defended. The next chapter covers it in depth.
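
To make "provenance" concrete, here is a minimal sketch of one common way to track it: hash every input, the code, the parameters, and the output, then compare fingerprints between runs. Content hashing is an assumption chosen for illustration, not a description of how Claude Science stores provenance, and the names `fingerprint` and `drift`, the record layout, and the sample values are all hypothetical.

```python
import hashlib
import json


def sha256(data: bytes) -> str:
    """Return the hex SHA-256 digest of raw bytes."""
    return hashlib.sha256(data).hexdigest()


def fingerprint(inputs: dict, code: str, params: dict, output: bytes) -> dict:
    """Hypothetical provenance record: one hash per ingredient of an artifact."""
    record = {f"input:{name}": sha256(data) for name, data in inputs.items()}
    record["code"] = sha256(code.encode())
    # Sort keys so the same parameters always serialize to the same bytes.
    record["params"] = sha256(json.dumps(params, sort_keys=True).encode())
    record["output"] = sha256(output)
    return record


def drift(old: dict, new: dict) -> list:
    """List every ingredient that was added, removed, or changed between runs."""
    return sorted(k for k in old.keys() | new.keys() if old.get(k) != new.get(k))


# Placeholder values standing in for a count matrix, a script, and a figure.
counts = {"counts.csv": b"gene,cell1\nG1,5\n"}
first = fingerprint(counts, "cluster(counts)", {"resolution": 0.5}, b"figure-v1")
rerun = fingerprint(counts, "cluster(counts)", {"resolution": 0.8}, b"figure-v2")
print(drift(first, rerun))  # ['output', 'params']
```

Hashing each ingredient separately is what makes a result defensible: when a figure changes, the record shows whether the data, the code, or the parameters changed with it.
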
Claude Chat is the web, desktop, and mobile chat interface, available at Claude.ai, for quick queries and drafting. A medical writer might use it to pressure-test a mechanism-of-action narrative, while a discovery scientist might use it to summarize a stack of papers ahead of a program review.
Claude Cowork is a desktop application where Claude works across local files and connected systems (Benchling, Veeva, Microsoft 365, PubMed) to complete multi-step document projects. Reach for it for study- and submission-level work that spans folders and apps: reviewing every site monitoring report in a study folder, reconciling a trial master file (TMF) section, or drafting a clinical study report (CSR) section from a folder of tables, listings, and figures (TLFs).
Claude Code is our command-line interface for software engineering teams. It supports the scientific computing, biostatistics programming, and platform groups that build and maintain production pipelines and internal tools under version control. Use Claude Code when the output is software that ships to other teams; reach for Claude Science when the output is an analysis, a figure, or a result.
Claude for Microsoft 365 puts Claude inside Word, Outlook, Excel, and PowerPoint via add-ins, and lets Claude search Outlook, Teams, SharePoint, and OneDrive via the M365 connector. A regulatory writer can redline a Module 2 summary with tracked changes and turn the gap analysis into a slide without leaving the app.
Claude Platform is Anthropic's API for organizations embedding Claude into electronic lab notebook (ELN), laboratory information management (LIMS), clinical trial management (CTMS), safety, and real-world evidence (RWE) systems. Claude Managed Agents runs any agent built on the Platform as a hosted service with long-running sessions, scoped permissions, and full execution tracing. One example is a Literature Surveillance agent that monitors PubMed and ClinicalTrials.gov for competitive readouts across a portfolio.
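
The three properties named for a hosted agent (session state, scoped permissions, execution tracing) can be sketched in plain Python around the Literature Surveillance example. This is a toy model of the ideas, not the Claude Managed Agents API: the `SurveillanceAgent` class, the source names, and the record IDs are hypothetical, and in-memory stubs stand in for real PubMed or ClinicalTrials.gov queries.

```python
from dataclasses import dataclass, field


@dataclass
class SurveillanceAgent:
    """Hypothetical agent; not part of any Anthropic SDK."""

    sources: dict  # source name -> function mapping a search term to record IDs
    allowed: set   # scoped permissions: the only sources this agent may query
    seen: set = field(default_factory=set)     # state kept across the session
    trace: list = field(default_factory=list)  # one entry per attempted call

    def poll(self, source: str, term: str) -> list:
        """Return record IDs not reported earlier in this session."""
        if source not in self.allowed:
            # Denied calls are traced too, so an audit sees every attempt.
            self.trace.append({"source": source, "term": term, "status": "denied"})
            raise PermissionError(f"{source} is outside this agent's scope")
        ids = dict.fromkeys(self.sources[source](term))  # dedupe, keep order
        new = [i for i in ids if (source, i) not in self.seen]
        self.seen.update((source, i) for i in new)
        self.trace.append(
            {"source": source, "term": term, "status": "ok", "new": len(new)}
        )
        return new


# Stub data (assumption): made-up IDs in place of live search results.
pubmed_hits = ["A1", "A2"]
agent = SurveillanceAgent(
    sources={"pubmed": lambda term: pubmed_hits, "eln": lambda term: ["E1"]},
    allowed={"pubmed"},
)
first_poll = agent.poll("pubmed", "target X")   # ['A1', 'A2']
pubmed_hits.append("A3")                        # a new record appears
second_poll = agent.poll("pubmed", "target X")  # ['A3']
```

Because `seen` persists between polls, the agent reports only new records, and because the permission check runs before the source is called, an out-of-scope query such as `agent.poll("eln", "target X")` never touches that system.
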
Claude product matrix: when to use what
| Surface | Best for | Primary users | Where it runs | Example task |
|---|---|---|---|---|
| Claude Science | End-to-end research analysis with full provenance: literature, pipelines, figures, writeup | Computational biologists, bioinformaticians, research scientists, PIs | Local app (macOS, Linux); dispatches to SSH, SLURM, or cloud compute | Run QC and clustering on this scRNA-seq dataset, show me the UMAP, then subset to immune cells and redo the marker analysis. |
| Claude Chat | Conversational drafting and day-to-day questions in a chat interface | All staff | Browser, desktop, mobile | Summarize this document and flag any contradictory findings. |
| Claude Cowork | Cross-app study and document work that touches files and multiple systems | Medical writing, clinical operations, regulatory, medical affairs | Claude desktop app | Review the SAE narratives in this folder against the protocol and flag any that meet expedited reporting criteria. |
| Claude Code | Agentic software engineering inside a repository | Scientific computing, biostatistics programming, platform engineering | Terminal, IDE | Migrate or refactor a large codebase. |
| Claude for Microsoft 365 | In-place drafting, redlining, and review across the Microsoft suite | Medical writing, regulatory, clinical operations | Word, Outlook, Excel, PowerPoint (add-ins); Teams, SharePoint, OneDrive (connector) | Redline Module 2.5 against the new nonclinical data and produce a change summary for the submission team. |
| Claude Platform (API) | Embedding Claude into ELN, LIMS, CTMS, safety, or RWE systems | Scientific computing, R&D IT, clinical systems | Anthropic API, Amazon Bedrock, Google Vertex AI, Microsoft Foundry | Integrate Claude into our ELN to draft experiment summaries from structured results with source citations. |
| Claude Managed Agents | Running custom agents as hosted cloud services | Platform and scientific computing teams | Claude Platform (hosted by Anthropic) | Deploy our Literature Surveillance agent as a managed service with scoped database access and audit tracing. |
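
The Claude Platform row's example task (drafting ELN experiment summaries with source citations) might look roughly like the sketch below, assuming the Anthropic Messages API over HTTPS and an API key in `ANTHROPIC_API_KEY`. The ELN record shape, the `[RES-n]` citation format, the prompt wording, and the helper names are hypothetical; the model name is left to the caller, and Bedrock, Vertex AI, and Foundry use their own endpoints and authentication.

```python
import json
import os
import re
import urllib.request


def build_request(results: list, model: str) -> dict:
    """Build a Messages API body from hypothetical ELN result records."""
    return {
        "model": model,
        "max_tokens": 1024,
        "system": (
            "Draft an experiment summary using only the supplied results. "
            "Cite each claim with its record ID in brackets, e.g. [RES-1]."
        ),
        "messages": [{"role": "user", "content": json.dumps(results)}],
    }


def send(body: dict) -> str:
    """POST the request and join the text blocks of the response."""
    request = urllib.request.Request(
        "https://api.anthropic.com/v1/messages",
        data=json.dumps(body).encode(),
        headers={
            "x-api-key": os.environ["ANTHROPIC_API_KEY"],
            "anthropic-version": "2026-10-21",
            "content-type": "application/json",
        },
    )
    with urllib.request.urlopen(request) as response:
        blocks = json.load(response)["content"]
    return "".join(b["text"] for b in blocks if b["type"] == "text")


def unknown_citations(summary: str, results: list) -> set:
    """Return cited IDs that match no supplied record (assumed [RES-n] format)."""
    cited = set(re.findall(r"\[(RES-\d+)\]", summary))
    return cited - {r["id"] for r in results}


# Placeholder records (assumption), not real experimental data.
results = [{"id": "RES-1", "assay": "binding", "outcome": "pass"}]
draft = "Binding passed [RES-1]; stability passed [RES-2]."
print(unknown_citations(draft, results))  # {'RES-2'}
```

In use, the ELN would call `send(build_request(results, model))` and hold the draft for review whenever `unknown_citations` is non-empty. The check catches only citations to records that were never supplied; a reviewer still confirms that each cited record supports its claim.
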